# The crew in GitHub Actions

`review.yml` has five jobs.

- **crew** runs on each ready pull request from a branch of this repository. It has the model key and a read-only
  token, and runs the pull request's code only inside the sandbox. Dependabot's pull requests and pull requests
  from forks are skipped, and so are the crew's own stacked pull requests (branches `review-crew/pr-N` into
  another branch).
- **write** runs after **crew**. It has the write token, no model key, and runs none of the pull request's code. When
  `offer_fixes` is on, it offers the fixes as suggested changes or one stacked pull request. It records the mark
  for this head, updates the crew's one comment, and in enforce mode asks for reviewers and sets the check
  `review-crew / people`.
- **recount** runs on each review, and on each edit of the pull request. In enforce mode it counts approvals again; otherwise it does nothing.
- **dismiss** runs on a comment that starts with `/crew dismiss` (see "Dismissing a finding").
- **queue** runs in a merge queue (see "Merge queues").

The mark is a check run named `review-crew / mark` on the head it describes. It says which head the crew last
reviewed to the end and how many people must approve. A later push reviews only what changed since that head.
After a force push, a merge into the branch (of the base, say), or when there is no mark, the crew reviews the
whole pull request. The classifier always reads the whole pull request. A later push never lowers how many people
must approve, so a push cannot undo a count that an earlier review asked for. A force push starts the count again,
so an author who force-pushes can have the changes reviewed afresh until a run comes back clean. The hard gate
below does not close that gap.
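
A minimal sketch of how the mark decides what to review and how many people must approve. `Mark`, `plan_review`
and the push kinds are hypothetical names, not the crew's own code.

```python
from dataclasses import dataclass
from typing import Optional, Tuple


@dataclass(frozen=True)
class Mark:  # hypothetical shape of what `review-crew / mark` records
    head: str    # the head last reviewed to the end
    people: int  # how many people must approve


def plan_review(mark: Optional[Mark], push: str, asked: int) -> Tuple[Optional[str], int]:
    """Return (head to review from, people needed). A head of None means the whole pull request.

    push is "plain", "merge" or "force" (hypothetical labels); asked is this run's own count.
    """
    if mark is None or push == "force":
        return None, asked  # whole review, and the count starts again
    since = mark.head if push == "plain" else None  # a merge also means a whole review
    return since, max(asked, mark.people)  # never below the earlier count
```

In this sketch a merge widens the review but keeps the earlier count; only a force push drops it.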

Try it on a scratch repository first.

## Install

1. Copy this app's folder (`pr-review-crew/` in claude-quickstarts) into your repository as `tools/pr-crew/`.
   Leave out `tinyshop/` and `tests/`, or your own pytest run would collect their tests.
2. Copy `ci/review.yml` to `.github/workflows/review.yml`.
3. Add your Anthropic API key as the repository secret `ANTHROPIC_API_KEY`.
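
Steps 1 and 2 can be scripted. A minimal sketch, assuming you have both folders checked out locally and
`tools/pr-crew/` does not exist yet; `install` is a hypothetical helper. Step 3 still happens on GitHub.

```python
import shutil
from pathlib import Path


def install(app: Path, repo: Path) -> None:
    """Hypothetical helper: app is pr-review-crew/, repo is your repository's root."""

    def skip(directory, names):
        # Leave out tinyshop/ and tests/ only at the app's top level.
        return {"tinyshop", "tests"} & set(names) if Path(directory) == app else set()

    # Assumption: tools/pr-crew/ does not exist yet; copytree fails if it does.
    shutil.copytree(app, repo / "tools" / "pr-crew", ignore=skip)
    workflows = repo / ".github" / "workflows"
    workflows.mkdir(parents=True, exist_ok=True)
    shutil.copy(app / "ci" / "review.yml", workflows / "review.yml")
```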

In a brand-new repository, GitHub started no pull request runs until some workflow had run once on a push. If
nothing starts, push any workflow that runs on a push first.

## Start in observe mode

`mode = "observe"` in `crew.toml` is the default. The comment and `report.json` say how many people the crew
would ask for. The crew changes nothing but its one comment and its neutral mark check, and your branch rules stay
as they are. Watch a few weeks of pull requests before you turn on enforce mode. Look hardest at the ones it would
have let through with no person.

In observe mode the crew's check stays green whatever it finds. A run that stopped early or reached its cap still
passes, with a warning on the run. The crew offers no fixes: no suggested change, no branch and no stacked pull
request. Its comment still lists each finding, and the fixes and their tests are in the run's artifact. To offer
fixes while you watch, set `offer_fixes = true` under `[review]`.

In enforce mode fixes are offered unless you set `offer_fixes = false`, and the check fails on a finding at or over
the score line, as the command line's exit code says (0 nothing found, 1 a finding, 2 stopped, 3 the cap).
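
The two modes differ in two defaults, sketched here with hypothetical function names.

```python
from typing import Optional


def offers_fixes(mode: str, offer_fixes: Optional[bool] = None) -> bool:
    """An explicit `offer_fixes` wins; left unset, fixes are offered only in enforce mode."""
    return mode == "enforce" if offer_fixes is None else offer_fixes


def fails_on_finding(mode: str, exit_code: int) -> bool:
    """Exit code 1 is a finding at or over the score line; in observe mode the check stays green whatever it finds."""
    return mode == "enforce" and exit_code == 1
```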

## Later pushes

Each run saves its report as the artifact `crew-report`, kept for 30 days, and the mark names that run. The next
run on the pull request reads that report and treats it as untrusted, since the job that wrote it ran the pull
request's code. It checks each file's size and each finding's name, path and patch, and runs the earlier tests only
inside the sandbox. The earlier report can add findings but never lowers how many people must approve.

- Earlier findings keep their names, proven or not. New findings go on from the last number, so B2 stays B2 and
  the next one is B3. A finding that was not proven stays in the folded list, with no test run again.
- Each earlier proof test runs again on the new head, with no model call. If it now passes, the comment says the
  bug was fixed since. If it still fails, the finding stays in the comment.
- An earlier fix that still applies and still passes stays in the offer, at no model cost. One that no longer
  applies or no longer passes goes back to the patcher. Fixes to one file are checked in the order they were
  made, each on top of the one before, as the patcher made them.
- A finding whose fix did not stand goes back to the patcher only when its file changed since the last review.
  Otherwise the comment keeps what the patcher said before.
- The bug hunting agent is told what is already filed, so it looks for new bugs.
- After a merge into the branch, the crew reviews the whole pull request again and keeps the earlier names. After
  a force push it reviews the whole pull request too. The names stay when an earlier commit that the crew marked is
  still in the pull request; a force push that rewrites every marked commit loses them, and the crew starts over.
- An earlier fix stays in the offer only if its earlier review did not fail it or object to it. The comment says it
  was carried from an earlier push, that its tests ran again, and that it was not reviewed again. When the run has
  new fixes to review, the carried ones are reviewed with them.
- A finding whose test no longer runs on the new head reads "its test no longer runs here; a person decides". It
  no longer counts toward the exit code, but it still counts toward how many people must approve.
- With no earlier report (the first run, or one older than 30 days), the crew reviews the whole pull request.
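
These rules can be sketched as one decision per earlier finding. The functions and state labels are hypothetical.

```python
def next_name(used) -> str:
    """Go on from the last number; used should include fixed and dismissed names."""
    last = max((int(name[1:]) for name in used), default=0)
    return f"B{last + 1}"


def carry(proven: bool, test: str, fix: str, file_changed: bool) -> str:
    """test: "passes", "fails" or "does not run" on the new head (hypothetical labels).
    fix: "holds" (still applies and passes, and its earlier review did not fail it or object to it),
    "broke" (no longer applies or passes) or "did not stand".
    """
    if not proven:
        return "folded list"  # no test is run again
    if test == "does not run":
        return "a person decides"
    if test == "passes":
        return "fixed since"
    if fix == "holds":
        return "stays in the offer"  # no model call
    if fix == "broke":
        return "patcher"
    return "patcher" if file_changed else "keep the earlier note"
```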

## Dismissing a finding

A person with write access to the repository (write, maintain or admin, as GitHub reports it) can set a finding
aside with a comment whose first line is `/crew dismiss B2` followed by a reason. The author may do it too. Bots
cannot, and neither can anyone with read or triage access.

- At once, the dismiss job lists the finding in the crew's comment, with who dismissed it and why.
- From the crew's next run on the pull request (the next push, or a retarget), the finding leaves the offer and
  no longer counts toward the exit code. It stays in the comment, listed as dismissed and by whom.
- A dismissal never lowers how many people must approve. A reviewer still sees the finding.
- A later comment for the same finding replaces the earlier one.
- A dismissal applies only to a finding filed before the comment was written. The command must start the comment's
  first line, and an edited comment does not count. A dismissed name is never given to a new finding.
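
A minimal sketch of which comments count as a dismissal. `parse_dismissal` and its arguments are hypothetical, and
it assumes the reason is required and sits on the first line.

```python
import re
from typing import Dict, Optional, Tuple

# Assumption: a name like B2, then a reason on the same line.
COMMAND = re.compile(r"/crew dismiss (B[0-9]+)\s+(\S.*)")
CAN_DISMISS = {"write", "maintain", "admin"}


def parse_dismissal(body: str, role: str, is_bot: bool, edited: bool,
                    written_at: int, filed_at: Dict[str, int]) -> Optional[Tuple[str, str]]:
    """Return (name, reason), or None. Times are Unix seconds; filed_at maps a name to when it was filed."""
    if is_bot or edited or role not in CAN_DISMISS:
        return None
    first_line = body.split("\n", 1)[0].rstrip()
    match = COMMAND.fullmatch(first_line)  # the command must start the line
    if match is None:
        return None
    name, reason = match.groups()
    if name not in filed_at or filed_at[name] >= written_at:
        return None  # only a finding filed before the comment was written
    return name, reason
```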

## Merge queues

With a merge queue, GitHub asks for the required checks again on the queue's own commit. The queue job answers for
`review-crew / people`. It checks out only the default branch, holds no model key and runs none of the pull
request's code. It passes the check on the queue's commit only when the pull request's own people check passed, on
the same head, set by the same app. Otherwise it fails the check, so the queue drops the pull request with a
reason. It always fails a pull request from a fork, and one whose people check does not carry the crew's own
title. The number of approvals needed still comes from the pull request's own list of changed files, and the queue
does not bring a branch up to date before that count. In observe mode the queue job sets nothing.

With the hard gate, the queue job in `gate.yml` sets the check with your App. It runs from the default branch,
after the run of the queue job in `review.yml`, so your App's key never reaches the queue's branch, which holds the
pull request's code.
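
The queue job's verdict can be sketched as below. `PeopleCheck`, `queue_verdict` and the reason strings are
hypothetical, and the title test is reduced to a flag.

```python
from dataclasses import dataclass
from typing import Optional, Tuple


@dataclass(frozen=True)
class PeopleCheck:  # hypothetical view of the pull request's own people check
    passed: bool
    head: str
    app: str
    crew_title: bool  # whether it carries the crew's own title


def queue_verdict(mode: str, from_fork: bool, head: str, app: str,
                  check: Optional[PeopleCheck]) -> Optional[Tuple[str, str]]:
    """Return (conclusion, reason) for the queue's commit, or None to set nothing."""
    if mode == "observe":
        return None
    if from_fork:
        return "failure", "pull request from a fork"
    if check is None or not check.crew_title:
        return "failure", "no people check from the crew"
    if check.head != head or check.app != app:
        return "failure", "check is for another head or from another app"
    if not check.passed:
        return "failure", "people check did not pass"
    return "success", "people check passed on this head"
```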

## Stacked pull requests

A pull request into another branch is reviewed against that branch, so the crew sees only its own change. Its
`crew.toml`, rules files and protected paths still come from the default branch, never from the branch below it.
Its count goes on a check of its own, `review-crew / people (stacked)`, so a pass earned against another branch never
satisfies the required check on the default branch. The one exception is a stack that GitHub itself keeps: when
GitHub ties the pull request to a stack whose base is the default branch, that branch's required checks apply to
every layer, so the crew sets `review-crew / people` there.

When a pull request is retargeted (to the default branch after the one below merges, say), its check waits until
the crew has reviewed it whole and counted people for the new base. That count never drops below an earlier one.
The crew's own stacked pull requests are skipped, unless they go into the default branch.
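
A minimal sketch of which check gets the count and which stacked pull requests are skipped. The function names are
hypothetical, and `stack_base` stands for whatever GitHub reports as the base of a stack it keeps.

```python
import re
from typing import Optional


def people_check_name(base: str, default: str, stack_base: Optional[str] = None) -> str:
    """stack_base is None when GitHub ties the pull request to no stack (assumed input)."""
    if base == default or stack_base == default:
        return "review-crew / people"
    return "review-crew / people (stacked)"  # cannot satisfy the required check


def skips_own_stack(branch: str, base: str, default: str) -> bool:
    """The crew's own branches are skipped unless they go into the default branch."""
    return re.fullmatch(r"review-crew/pr-[0-9]+", branch) is not None and base != default
```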

## Edits of the title or description

An edit reruns the crew only when the base changed or the head has no review yet. It never turns a failed crew job
green: if the crew's last review of this head failed, the edit's run fails too.
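
A small sketch of the two rules, with a hypothetical `on_edit`. An earlier failure on this head carries over
to the edit's run.

```python
from typing import Optional, Tuple


def on_edit(base_changed: bool, last_review: Optional[str]) -> Tuple[bool, bool]:
    """Return (rerun, must_fail). last_review is "passed", "failed" or None for no review of this head."""
    rerun = base_changed or last_review is None
    must_fail = last_review == "failed"  # a failed review stays failed
    return rerun, must_fail
```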

## What enforce mode needs from your repository

1. In `crew.toml` on the default branch, set `mode = "enforce"` and list `reviewers` (GitHub logins).
2. In branch protection or a ruleset for the default branch, require the check `review-crew / people`, with
   GitHub Actions as its source, and turn on "Require branches to be up to date before merging". The crew counts
   people from GitHub's list of the pull request's changed files, and a branch that is behind can merge changes
   that list does not show, such as edits to a file that an earlier merged commit moved.
3. Set GitHub's own count of required approvals to 0. That count is one number for every pull request on the
   branch, and no workflow can change it per pull request, so the crew's check does the counting: none for a
   low-risk change with no proven finding, one for a medium-risk change or any proven finding, two for a high-risk
   change. If you want a person on every change, keep GitHub's count at 1 instead.
4. List `.github/` and `tools/pr-crew/` in `CODEOWNERS` and turn on "Require review from Code Owners", so a
   change to the workflow or the crew needs its owners.
5. For the crew's stacked pull request, you may turn on "Allow GitHub Actions to create and approve pull requests" in
   the repository's Actions settings. It is off by default, and it also lets any workflow approve pull requests.
   With it off, the crew still pushes the branch and the comment links to GitHub's form to open the pull request.
   A pull request opened with the Actions token gets a workflow run that waits as "Action required", with no
   jobs, until someone approves it. So the stacked pull request shows no checks until a person approves that run,
   pushes to it, or closes and reopens it. The crew rewrites `review-crew/pr-N` on each run, so
   commit your own changes elsewhere. When a later push offers its fixes as suggested changes, or no fix remains,
   the crew closes its own stacked pull request with a comment saying why. A suggestion already on the pull request
   is not posted again.
6. With the check required, pull requests the crew skips (Dependabot's and forks') never get it from the crew,
   and the recount job skips them too. They need an admin to merge, or a ruleset exception for those authors.
   With GitHub Actions as the check's source, though, a fork can pass it with a job of that name in a workflow in
   its own commits, unless your Actions settings hold its runs for approval. The hard gate below stops that.
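
The count in step 3 can be sketched as below; `people_needed` is a hypothetical name, not the crew's own function.

```python
def people_needed(risk: str, proven_findings: int) -> int:
    """Hypothetical helper. risk is "low", "medium" or "high"."""
    by_risk = {"low": 0, "medium": 1, "high": 2}[risk]
    # A finding that a test proved asks for at least one person, whatever the risk.
    return max(by_risk, 1 if proven_findings > 0 else 0)
```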

If your repository belongs to an organization, a ruleset's "Required reviewers" rule can also ask a team for
approvals on paths you choose. That covers your critical areas without the crew.

## What the check guards against

The check guards against honest mistakes. People cannot create or edit check runs; only apps can. But every
workflow in the repository runs as the same GitHub Actions app, and anyone who can push a branch can add a
workflow that sets the same check on any pull request. A fork's workflow runs can set it on the fork's own commits.
So with GitHub's count at 0, someone who sets out to skip review can do so.

For a hard gate, `gate.yml` moves the check to your own GitHub App.

1. Copy `ci/gate.yml` into `.github/workflows/`.
2. Make an App with write permission on checks and read permission on pull requests, and install it.
3. Put its ID and key in the secrets `CREW_APP_ID` and `CREW_APP_KEY` of an environment named `crew-gate` that
   only the default branch may use, and its slug in the variable `CREW_APP_SLUG`.
4. Set `gate = "app"` under `[review]` and pin the required check `review-crew / people` to your App.
5. Keep requiring branches to be up to date: the App counts from the same list of changed files.

The gate runs from the default branch when each review run starts, while the check waits, and after it ends. It
checks that run's file, pull request, branch and head, works out the critical areas again from the default branch
and GitHub's own list of changed files, treats a changed base as doubt, and never lowers the App's earlier count.

Two gate runs for the same head can overlap, and the one that posts last sets the check. In the few seconds
between reading approvals and posting, a dismissed approval can still count, or a waiting check can land after the
result. The next review event sets it right.
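
A minimal sketch of the gate's count, with a hypothetical `gate_count`; it leaves out the checks on the run and
the changed base. `filename` and `previous_filename` are the fields of GitHub's list of a pull request's files.

```python
from typing import Callable


def gate_count(files: list, is_critical: Callable[[str], bool],
               reported: int, earlier: int) -> int:
    """Return how many people must approve."""
    # Old names count too.
    names = [n for f in files for n in (f["filename"], f.get("previous_filename")) if n]
    # The critical areas are worked out from the default branch.
    touches = any(is_critical(n) for n in names)
    return max(reported, 2 if touches else 0, earlier)  # never below the App's earlier count
```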

## What the check counts

- People with write access who wrote none of the pull request's commits, whose latest review approves the current
  head. The person who opened it never counts, and neither does anyone who committed to it, accepting one of the
  crew's suggested changes included. Who wrote a commit comes from its author and committer as GitHub links them,
  so one person can pass as another, and GitHub lists at most 250 commits. An approval of an older head does not
  count, a later request for changes takes an approval back, and bots never count.
- How many are needed comes from the mark for this head. It is two whenever GitHub's own list of changed files,
  old names included, touches a critical area. Until the crew has marked the current head, the check waits.
- The count for low and medium changes comes from the crew's report, written by the job that ran the pull
  request's code in the sandbox. Keep the sandbox on.
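
Who counts can be sketched as a filter over the reviews. `Review` and `approvers` are hypothetical, and the states are
GitHub's review states.

```python
from dataclasses import dataclass
from typing import Iterable, Set


@dataclass(frozen=True)
class Review:  # hypothetical view of one review
    login: str
    state: str   # "APPROVED", "CHANGES_REQUESTED", "COMMENTED" or "DISMISSED"
    commit: str  # the head it was given on
    bot: bool = False


def approvers(reviews: Iterable[Review], head: str, writers: Set[str],
              opener: str, committers: Set[str]) -> Set[str]:
    """reviews come oldest first; committers holds each commit's author and committer."""
    latest = {}
    for review in reviews:
        latest[review.login] = review
    return {
        login for login, r in latest.items()
        if r.state == "APPROVED" and r.commit == head and not r.bot
        and login in writers and login != opener and login not in committers
    }
```

The check would pass when the size of that set reaches the number in the mark for this head.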
